# Quarterly Review Prep — Jordan & Casey Miller

> **Fictional sample client.** Every name, figure, and date in this document is
> illustrative and drawn from no system. It is a sample of what `/pre-meeting`
> produces for a real household once your systems are connected. Nothing here
> was pulled from, or should ever be written to, any connected tool.

## Executive Summary

The Millers are three to five years from retirement. Equities sit 5 points
above their target in the assigned 60/35/5 model, which puts the portfolio
outside that model, and the portfolio trailed its blended benchmark by 0.3
points this quarter. The meeting is likely to turn on three topics: the
rebalancing decision, a Roth conversion while Jordan's consulting income is
down, and the umbrella policy review that's been open since spring.

## Data Note

- **Sources and as-of:**
  - CRM and portfolio platform, as of 2026-09-25
  - Meeting notes, through the 8/02 meeting
  - Email, through 9/25
  - Planning platform, plan last updated 2026-05-14
  - Portfolio analytics platform, run 2026-09-25
- **Analytics subject:** built from today's holdings, saved as *Miller — Pre-Meeting 2026-09-25*.
- **Figures computed on:** $2.4M (the $2.41M AUM, rounded). Nothing excluded.
- **Reference:** assigned model 60/35/5, as of 2026-06-30.

---

## 1. Client Snapshot

*On a real client: pulled from your CRM (Redtail, Wealthbox, or Salesforce).*

| | |
|---|---|
| Household | Jordan (61) & Casey (58) Miller, married |
| Clients since | 2016 |
| AUM | $2.41M across 4 accounts |
| Risk profile | Moderate (60/35/5 target) |
| Upcoming dates | Jordan turns 62 in March — Social Security election window opens |

Accounts: joint brokerage ($1.12M), Jordan rollover IRA ($870K), Casey Roth
IRA ($310K), cash management ($110K).
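
A minimal sketch of how the account balances reconcile to the AUM figure in the
snapshot table, assuming these four accounts are the whole household. The names
`accounts_k` and `aum_k` are hypothetical.

```python
# Hypothetical names. Balances are in thousands of dollars, from the list above.
# Assumption: these four accounts make up all of the household's AUM.
accounts_k = {
    "joint brokerage": 1120,
    "Jordan rollover IRA": 870,
    "Casey Roth IRA": 310,
    "cash management": 110,
}

aum_k = sum(accounts_k.values())  # total, in thousands of dollars
print(f"${aum_k / 1000:.2f}M across {len(accounts_k)} accounts")
# prints "$2.41M across 4 accounts"
```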

## 2. Relationship Signals

*On a real client: sourced from meeting notes (Zocks) and CRM notes fields, each signal cited.*

- Casey mentioned in the June review that her firm may offer early-retirement
  packages this fall — revisit. *(per meeting notes, 6/11)*
- New grandchild arrived in July; the Millers asked about 529s. *(per CRM notes)*
- Jordan has sounded anxious about market headlines twice this quarter — lead
  with the plan, not the portfolio. *(per meeting notes, 8/02)*

## 3. Since We Last Met

*On a real client: open items from your CRM task list, correspondence from email.*

| Item | Owner | Status |
|---|---|---|
| Umbrella liability quote | Advisor | Open — carrier quote received, needs review |
| Update beneficiaries on rollover IRA | Millers | Done (7/18) |
| 529 options for new grandchild | Advisor | Open — draft comparison ready |

## 4. Portfolio Review

*On a real client: performance, drift, and flows pulled from your portfolio platform (Orion Connect, Addepar, or Envestnet/Tamarac). Holdings, balances, and flows can also come from your custodian (Schwab).*

**Performance (net of fees, as the platform reports it):**

| | QTD | YTD |
|---|---|---|
| Portfolio | +3.8% | +9.2% |
| Blended benchmark (60/35/5) | +4.1% | +9.6% |
| Difference | −0.3 pts | −0.4 pts |

The portfolio trails the blended benchmark, driven by the underweight in
international equity, which the portfolio platform reports as the top detractor.
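
A minimal sketch of the last row of the performance table, assuming the gap is
a simple subtraction of returns (portfolio minus benchmark) in percentage
points. A real platform may calculate it differently, and the variable names
are hypothetical.

```python
# Hypothetical names. Returns are in percent, from the performance table.
portfolio = {"QTD": 3.8, "YTD": 9.2}
benchmark = {"QTD": 4.1, "YTD": 9.6}

# Assumption: gap = portfolio return minus benchmark return, in points,
# rounded to one decimal to match the table.
gap = {period: round(portfolio[period] - benchmark[period], 1) for period in portfolio}
print(gap)  # prints {'QTD': -0.3, 'YTD': -0.4}
```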

| Asset class | Target | Actual | Drift |
|---|---|---|---|
| Equities | 60% | 65% | +5 pts |
| Fixed income | 35% | 30% | −5 pts |
| Cash | 5% | 5% | 0 pts |

Cash: $110K, or 4.6% of AUM (AUM includes the cash management account), which
the table rounds to 5%. No large flows this quarter.
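
A minimal sketch of the drift column and the cash share, assuming drift is
actual weight minus target weight and that the $110K is all of the household's
cash. The variable names are hypothetical.

```python
# Hypothetical names. Weights are in percent, from the allocation table.
target = {"equities": 60, "fixed income": 35, "cash": 5}
actual = {"equities": 65, "fixed income": 30, "cash": 5}

# Assumption: drift = actual minus target, in percentage points.
drift = {asset: actual[asset] - target[asset] for asset in target}
print(drift)  # prints {'equities': 5, 'fixed income': -5, 'cash': 0}

# Assumption: $110K is the only cash, measured against $2,410K of AUM.
cash_pct = 110 / 2410 * 100
print(round(cash_pct, 1), round(cash_pct))  # prints 4.6 5
```

Because both columns of weights sum to 100%, the drifts net to zero: the equity
overweight mirrors the fixed income underweight.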

**Current positioning:** the equity sleeve is US-heavy, roughly 80/20 domestic
to international against the model's 70/30, with the international underweight
concentrated in developed Europe. The sector mix inside that sleeve leans toward
technology. Fixed income is entirely domestic, as it is for most US households.
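
The 80/20 and 70/30 splits describe the equity sleeve, not the whole portfolio.
A minimal sketch of the same gap at the portfolio level, assuming the
approximate splits apply exactly to the 65% and 60% equity weights. The helper
`intl_weight` is hypothetical.

```python
def intl_weight(equity_pct, intl_share_pct):
    """Hypothetical helper: international equity as a percent of the portfolio."""
    return equity_pct * intl_share_pct / 100


# Assumption: the "roughly 80/20" split is treated as exact.
household = intl_weight(65, 20)  # 20% of a 65% equity sleeve
model = intl_weight(60, 30)      # 30% of a 60% equity sleeve
print(household, model, household - model)  # prints 13.0 18.0 -5.0
```

On those assumptions, the household is about 5 points underweight international
equity even though it is overweight equities overall.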

*On a real client: the three reads below come from your portfolio analytics and
risk platform, folded in on the doc's first pass.*

**Portfolio analytics:**
- *Volatility & risk drivers:* 11.2% annualized, driven by the equity overweight
  and the technology concentration; outside the 60/35/5 model's profile.
- *Stress test impact:* a hypothetical 2022-style rate shock (not a forecast)
  would cost current holdings an estimated 14.8%, about $355K. That is 2.1
  points worse than the model and outside the model's profile.
- *Allocation vs. closest model:* nearest match is Moderate Growth 65/35; the
  household sits 5 points above its assigned 60/35/5 on equity.
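
A minimal sketch of the dollar arithmetic behind the stress test line, assuming
the loss applies to the $2.4M base in the Data Note. The model's loss here is
inferred from the 2.1-point gap rather than reported, and the variable names
are hypothetical.

```python
# Hypothetical names. Assumption: the base is the $2.4M from the Data Note.
base = 2_400_000
household_loss_pct = 14.8  # estimated loss under the hypothetical shock
gap_pts = 2.1              # points worse than the model

household_loss = base * household_loss_pct / 100
model_loss_pct = household_loss_pct - gap_pts  # inferred, not reported
extra_loss = base * gap_pts / 100              # dollar size of the gap

print(f"${household_loss:,.0f}")  # prints $355,200
print(f"{model_loss_pct:.1f}%")   # prints 12.7%
print(f"${extra_loss:,.0f}")      # prints $50,400
```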

## 5. Planning Opportunities

- **Rebalance:** equities 5 points over the 60/35/5 target — discuss whether to
  rebalance. A trim would realize gains: the portfolio platform shows about
  $14K of unrealized long-term gains in the overweight positions.
- **Roth conversion:** Jordan's consulting income is down this year; a partial
  conversion before Social Security starts is worth modeling.
- **529 funding:** the grandchild question from July — comparison is ready.
- **59½ next year (Casey):** penalty-free access begins; no action, just flag.
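
To size the rebalance item, a minimal sketch of the equity sale that would
return the household to target, assuming $2.41M of AUM, proceeds that stay in
the portfolio, and no taxes or trading costs. The helper `trim_to_target` is
hypothetical.

```python
def trim_to_target(aum, actual_pct, target_pct):
    """Hypothetical helper: dollars to sell to move from actual to target weight."""
    # Assumption: proceeds stay in the portfolio, so total AUM is unchanged,
    # and taxes and trading costs are ignored.
    return aum * (actual_pct - target_pct) / 100


trim = trim_to_target(2_410_000, 65, 60)
print(f"${trim:,.0f}")  # prints $120,500
```

The sketch sizes the sale only. How much of the $14K gain is realized depends
on which positions and lots are sold.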

**Plan snapshot** (planning platform, plan last updated 2026-05-14): Net worth
$3.2M — $3.5M assets, $0.3M liabilities · Probability of success 81% · Goals:
Retirement — $150,000 a year, starting 2030

## 6. Proposed Agenda (45 min)

1. How you're both feeling — Casey's work news, the new grandchild *(10 min)*
2. The quarter, the equity drift, and whether to rebalance *(15 min)*
3. Roth conversion opportunity *(10 min)*
4. Open items: umbrella policy, 529 *(5 min)*
5. Next steps *(5 min)*

## 7. Talking Points & Anticipated Questions

- The quarter trailed the blended benchmark by 0.3 points, driven by the
  international underweight — say so first, and plainly.
- The plan as the planning platform last ran it, in May: an 81% probability of
  success, with retirement starting in 2030.
- Expect: "Why are we behind the benchmark?" — the equity sleeve holds about
  80/20 domestic to international against the model's 70/30.
- Expect: "Should we take Social Security at 62?" Claiming age is worth
  modeling in the planning platform, including how long each of them expects
  to keep working.

## 8. Action Items Draft

- [ ] Rebalance decision — confirm in meeting
- [ ] Model partial Roth conversion; send summary
- [ ] Deliver 529 comparison
- [ ] Close umbrella policy review with quote decision
